# KYC Screener: managed-agent template

## Overview

Parses onboarding documents, runs the rules engine, screens against sanctions and politically exposed person (PEP) lists, and flags gaps. It shares its source with the [`kyc-screener`](../../plugins/agent-plugins/kyc-screener) Cowork plugin; this directory is the Managed Agent cookbook for `POST /v1/agents`.

## Deploy

```bash
export ANTHROPIC_API_KEY=sk-ant-...
export SCREENING_MCP_URL=...
# Run from this directory: the script path is relative to it.
../../scripts/deploy-managed-agent.sh kyc-screener
```
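
Both values in the Deploy block are placeholders, so a quick preflight check can catch a missed substitution before the deploy script runs. A minimal sketch: `require_env` is a hypothetical helper (not part of this repo), and it assumes that any value ending in `...` is an unfilled placeholder.

```bash
# Hypothetical helper: succeed only if every named variable is exported and filled in.
require_env() {
  local name value status=0
  for name in "$@"; do
    # printenv sees only exported variables, which is what a child script inherits.
    value=$(printenv "$name" || true)
    case "$value" in
      "")
        echo "missing: $name" >&2
        status=1
        ;;
      *...)
        # Assumption: a trailing "..." marks a placeholder such as sk-ant-...
        echo "placeholder: $name" >&2
        status=1
        ;;
    esac
  done
  return "$status"
}
```

Usage: `require_env ANTHROPIC_API_KEY SCREENING_MCP_URL && ../../scripts/deploy-managed-agent.sh kyc-screener`. The helper prints variable names only, never their values, so it does not echo the API key.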

## Steering events

See [`steering-examples.json`](./steering-examples.json) for example steering events.

## Security & handoffs

Onboarding documents are untrusted input, so the agent is split into three isolated tiers:

| Tier | Touches untrusted docs? | Tools | Connectors |
|---|---|---|---|
| **`doc-reader`** | **Yes** | `Read`, `Grep` only | None |
| `rules-engine` / Orchestrator | No | `Read`, `Grep`, `Glob`, `Agent` | screening (read-only) |
| **`escalator`** (Write-holder) | No | `Read`, `Write`, `Edit` | None |
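
The table implies an invariant: a tier that touches untrusted documents holds only `Read` and `Grep` and has no connector. A minimal sketch of checking it, assuming the table is transcribed into pipe-separated rows; the row format and `check_isolation` are hypothetical, not the template's own config format.

```bash
# Hypothetical row format: tier|touches-untrusted|tools|connector
tiers='doc-reader|yes|Read Grep|none
rules-engine|no|Read Grep Glob Agent|screening
escalator|no|Read Write Edit|none'

# Hypothetical helper: reads rows on stdin, fails if an untrusted tier is over-privileged.
check_isolation() {
  local tier untrusted tools connector tool status=0
  while IFS='|' read -r tier untrusted tools connector; do
    # Only tiers that see untrusted documents are constrained here.
    [ "$untrusted" = yes ] || continue
    # Unquoted on purpose: split the tool list on spaces.
    for tool in $tools; do
      case "$tool" in
        Read | Grep) ;;
        *) echo "$tier: tool not allowed: $tool"; status=1 ;;
      esac
    done
    if [ "$connector" != none ]; then
      echo "$tier: connector not allowed: $connector"
      status=1
    fi
  done
  return "$status"
}

printf '%s\n' "$tiers" | check_isolation && echo "isolation ok"  # prints "isolation ok"
```

The check uses an allowlist rather than a denylist, so any tool later granted to `doc-reader` fails the check until someone approves it explicitly.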

`doc-reader`, the only tier that touches untrusted documents, returns length-capped, schema-validated JSON. `escalator`, the only tier with `Write` and `Edit`, produces `./out/escalation-<packet>.xlsx`.

**Not guaranteed:** this agent only recommends a risk rating; the compliance officer makes the final decision.
